# SDKs
Source: https://modelcontextprotocol.io/docs/2026-07-28/sdk

Official SDKs for building with the Model Context Protocol (MCP)

Build MCP servers and clients using our official SDKs. SDKs are classified into tiers based on feature completeness, protocol support, and maintenance commitment. Learn more about [SDK tiers](/community/sdk-tiers).

## Available SDKs

| SDK | Repository | Tier |
| :- | :- | -: |
| [TypeScript](https://ts.sdk.modelcontextprotocol.io) | [modelcontextprotocol/typescript-sdk](https://github.com/modelcontextprotocol/typescript-sdk) | Tier 1 |
| [Python](https://py.sdk.modelcontextprotocol.io) | [modelcontextprotocol/python-sdk](https://github.com/modelcontextprotocol/python-sdk) | Tier 1 |
| [C#](https://csharp.sdk.modelcontextprotocol.io) | [modelcontextprotocol/csharp-sdk](https://github.com/modelcontextprotocol/csharp-sdk) | Tier 1 |
| [Go](https://go.sdk.modelcontextprotocol.io) | [modelcontextprotocol/go-sdk](https://github.com/modelcontextprotocol/go-sdk) | Tier 1 |
| [Rust](https://rust.sdk.modelcontextprotocol.io) | [modelcontextprotocol/rust-sdk](https://github.com/modelcontextprotocol/rust-sdk) | Tier 1 |
| [Ruby](https://ruby.sdk.modelcontextprotocol.io) | [modelcontextprotocol/ruby-sdk](https://github.com/modelcontextprotocol/ruby-sdk) | Tier 1 |
| Swift | [modelcontextprotocol/swift-sdk](https://github.com/modelcontextprotocol/swift-sdk) | Tier 1 |
| [Java](https://java.sdk.modelcontextprotocol.io) | [modelcontextprotocol/java-sdk](https://github.com/modelcontextprotocol/java-sdk) | Tier 2 |
| [PHP](https://php.sdk.modelcontextprotocol.io) | [modelcontextprotocol/php-sdk](https://github.com/modelcontextprotocol/php-sdk) | Tier 3 |
| [Kotlin](https://kotlin.sdk.modelcontextprotocol.io) | [modelcontextprotocol/kotlin-sdk](https://github.com/modelcontextprotocol/kotlin-sdk) | Tier 3 |

See [SDK Tiering System](/community/sdk-tiers) for details on what each tier means.

## Getting Started

Each SDK follows the idioms and best practices of its language. SDKs adopt new protocol revisions on their own schedules, so check each SDK's documentation for the revisions it supports. All SDKs support:

* Creating MCP servers that expose tools, resources, and prompts
* Building MCP clients that can connect to any MCP server that speaks a compatible protocol revision
* Communicating over local and remote transports
* Complying with the protocol through type-safe APIs
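
To give a sense of the plumbing an SDK handles for you, here is a minimal sketch of a server exposing one tool, written with only the Python standard library rather than any SDK's API. It uses newline-delimited JSON-RPC 2.0 messages (as used by the stdio transport) and the `tools/list` and `tools/call` method names and result shapes of the 2026-07-28 revision. The `add` tool and the `handle` and `serve` helpers are hypothetical, and the sketch omits version and capability exchange, input validation, resources, and prompts.

```python
import io
import json

# Hypothetical tool registry: one illustrative tool named "add".
TOOLS = {
    "add": {
        "description": "Add two numbers",
        "inputSchema": {
            "type": "object",
            "properties": {"a": {"type": "number"}, "b": {"type": "number"}},
            "required": ["a", "b"],
        },
        "handler": lambda args: args["a"] + args["b"],
    },
}


def handle(request):
    """Hypothetical helper: map one JSON-RPC request to one response."""
    method = request.get("method")
    params = request.get("params", {})
    response = {"jsonrpc": "2.0", "id": request["id"]}

    # Every result has a resultType.
    if method == "tools/list":
        response["result"] = {
            "resultType": "complete",
            "tools": [
                {
                    "name": name,
                    "description": tool["description"],
                    "inputSchema": tool["inputSchema"],
                }
                for name, tool in TOOLS.items()
            ],
            "ttlMs": 300000,
            "cacheScope": "public",
        }
    elif method == "tools/call":
        tool = TOOLS.get(params.get("name"))
        if tool is None:
            # -32602 is the JSON-RPC 2.0 code for invalid params.
            response["error"] = {"code": -32602, "message": "Unknown tool"}
        else:
            value = tool["handler"](params.get("arguments", {}))
            response["result"] = {
                "resultType": "complete",
                "content": [{"type": "text", "text": str(value)}],
            }
    else:
        # -32601 is the JSON-RPC 2.0 code for an unknown method.
        response["error"] = {"code": -32601, "message": "Method not found"}
    return response


def serve(reader, writer):
    """Hypothetical helper: read one JSON message per line, reply to requests."""
    for line in reader:
        if not line.strip():
            continue
        message = json.loads(line)
        if "id" not in message:
            continue  # Notifications carry no id and get no response.
        writer.write(json.dumps(handle(message)) + "\n")
        writer.flush()


# In-memory streams stand in for stdin and stdout.
call = {
    "jsonrpc": "2.0",
    "id": 1,
    "method": "tools/call",
    "params": {"name": "add", "arguments": {"a": 2, "b": 3}},
}
output = io.StringIO()
serve(io.StringIO(json.dumps(call) + "\n"), output)
print(output.getvalue(), end="")
# {"jsonrpc": "2.0", "id": 1, "result": {"resultType": "complete", "content": [{"type": "text", "text": "5"}]}}
```

Because `handle` knows nothing about how messages arrive, the same dispatch logic could sit behind a local or a remote transport; only `serve` would change.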

Visit the documentation site or repository for your chosen language to find installation instructions, documentation, and examples.
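
Because SDKs adopt revisions on their own schedules, it can help to confirm that your SDK and the server you want to reach share at least one revision. The sketch below is a simple offline compatibility check, not the protocol's own version negotiation. It assumes revisions are identified by `YYYY-MM-DD` strings such as `2026-07-28`. The `newest_common_revision` helper and both support lists are hypothetical; fill in the real values from each project's documentation.

```python
def newest_common_revision(sdk_revisions, server_revisions):
    """Hypothetical helper: return the newest revision both sides support."""
    common = set(sdk_revisions) & set(server_revisions)
    if not common:
        raise ValueError("No protocol revision is supported by both sides")
    # Assumption: identifiers are YYYY-MM-DD, so string order is date order.
    return max(common)


# Hypothetical support lists, not the actual support of any SDK or server.
sdk_supports = ["2025-06-18", "2025-11-25"]
server_supports = ["2025-11-25", "2026-07-28"]

print(newest_common_revision(sdk_supports, server_supports))  # 2025-11-25
```

In this made-up case the server's newest revision is not usable yet, since the SDK has not adopted it.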

## Next Steps

Ready to start building with MCP? Choose your path:

* [Build a Server](/docs/2026-07-28/develop/build-server): Learn how to create your first MCP server
* [Build a Client](/docs/2026-07-28/develop/build-client): Create applications that connect to MCP servers